# Connectors

## How tool references work

Plugins are **tool-agnostic**. They describe workflows in terms of categories (CRM, chat, email, etc.) rather than specific products. The `.mcp.json` file pre-configures specific MCP servers, but any other MCP server in the same category works too.

Many plugins use `~~category` placeholders in their files. The skills in this plugin name the category in plain words instead ("the CRM", "email", "the calendar", "call transcripts"). Either way, a skill refers to a category rather than a product, so any connector in that category works. The Placeholder column in the table below gives the shared name that other plugins use for each category.
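
The two naming styles point at the same thing, which a minimal sketch can show. The `PLAIN_WORDS` table and the `category_of` function are hypothetical, not part of the plugin, and pairing "call transcripts" with conversation intelligence is an assumption.

```python
# Hypothetical lookup from this plugin's plain wording to the shared category name.
PLAIN_WORDS = {
    "the crm": "CRM",
    "email": "email",
    "the calendar": "calendar",
    "call transcripts": "conversation intelligence",  # assumed pairing
}


def category_of(reference: str) -> str:
    """Return the shared category name for a placeholder or a plain-word reference."""
    if reference.startswith("~~"):
        return reference[2:]  # "~~CRM" becomes "CRM"
    return PLAIN_WORDS[reference.lower()]


print(category_of("~~CRM") == category_of("the CRM"))  # True
```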

Every skill also works with nothing connected: upload an export or paste notes, and the skill uses that as its input.
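
One way to picture that fallback is the sketch below. The `pick_source` function and its return values are hypothetical.

```python
from typing import Dict


def pick_source(category: str, connected: Dict[str, str]) -> str:
    """Hypothetical: choose where data for one category comes from.

    connected maps a category to whichever connector covers it.
    """
    if category in connected:
        return f"connector:{connected[category]}"
    return "supplied"  # nothing connected, so use the upload or notes


print(pick_source("CRM", {"CRM": "HubSpot"}))  # connector:HubSpot
print(pick_source("CRM", {}))                  # supplied
```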

## Connectors for this plugin

| Category | Placeholder | Included servers | Other options |
|----------|-------------|-----------------|---------------|
| CRM | `~~CRM` | HubSpot, Salesforce\*, Close, Monday | Pipedrive, Attio, Zoho CRM, Copper |
| Email | `~~email` | Gmail, Microsoft 365 (Outlook)\* |  |
| Calendar | `~~calendar` | Google Calendar, Calendly, Microsoft 365 (Outlook)\* |  |
| Chat | `~~chat` | Slack, Microsoft 365 (Teams)\* |  |
| Docs and knowledge base | `~~knowledge base` | Google Drive, Notion, Atlassian (Confluence), Microsoft 365 (SharePoint)\* | Box, Dropbox, Guru |
| Conversation intelligence | `~~conversation intelligence` | Gong, Fireflies, Zoom, Otter.ai | Granola, Fathom, Chorus |
| Data enrichment | `~~data enrichment` | Clay, ZoomInfo, Apollo, Lusha, Crunchbase | Clearbit |
| Sales engagement | `~~sales engagement` | Outreach, Apollo | Salesloft |
| Competitive intelligence | `~~competitive intelligence` | Similarweb | Crayon, Klue |
| Project tracker | `~~project tracker` | Atlassian (Jira) | Linear, Asana |
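
Some vendors appear in more than one row, so a single connection may cover several categories. The sketch below copies the Included servers column and checks coverage. The `INCLUDED` and `covered` names are hypothetical, and treating Microsoft 365 and Atlassian as one connector each is an assumption.

```python
from typing import List, Set

# Hypothetical copy of the "Included servers" column, keyed by placeholder name.
# Assumption: Microsoft 365 and Atlassian each count as a single connector.
INCLUDED = {
    "CRM": {"HubSpot", "Salesforce", "Close", "Monday"},
    "email": {"Gmail", "Microsoft 365"},
    "calendar": {"Google Calendar", "Calendly", "Microsoft 365"},
    "chat": {"Slack", "Microsoft 365"},
    "knowledge base": {"Google Drive", "Notion", "Atlassian", "Microsoft 365"},
    "conversation intelligence": {"Gong", "Fireflies", "Zoom", "Otter.ai"},
    "data enrichment": {"Clay", "ZoomInfo", "Apollo", "Lusha", "Crunchbase"},
    "sales engagement": {"Outreach", "Apollo"},
    "competitive intelligence": {"Similarweb"},
    "project tracker": {"Atlassian"},
}


def covered(connected: Set[str]) -> List[str]:
    """Return categories, in table order, with at least one connected server."""
    return [category for category, servers in INCLUDED.items() if servers & connected]


print(covered({"Microsoft 365"}))  # ['email', 'calendar', 'chat', 'knowledge base']
```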

## Salesforce and Microsoft 365

**Salesforce and Microsoft 365 (marked \* above) are included, and both need setup at the organization level: an admin enables the connector in Claude before people can sign in. For Salesforce, that includes setting up your org's Salesforce app.**

Once Salesforce or Microsoft 365 is connected, the skills use it the same way as any other tool in its category.

## Google Calendar, Gmail and Google Drive

Google Calendar, Gmail and Google Drive are listed in `.mcp.json` without a URL. Connect them in Claude's connector settings.
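
To see which entries have no URL, you could scan the file with something like this minimal sketch. It assumes servers sit under an `mcpServers` key and that "without a URL" means a missing or empty `url` field. The sample content, server names and URL are made up, not copied from this plugin's `.mcp.json`.

```python
import json
from typing import List

# Made-up sample; the layout, names and URL are assumptions.
SAMPLE = """
{
  "mcpServers": {
    "example-crm": {"type": "http", "url": "https://example.com/mcp"},
    "gmail": {"type": "http"},
    "google-drive": {"type": "http", "url": ""}
  }
}
"""


def servers_without_url(text: str) -> List[str]:
    """Hypothetical helper: list entries with no usable url."""
    servers = json.loads(text).get("mcpServers", {})
    return sorted(
        name
        for name, config in servers.items()
        # Skip entries started by a local "command", which need no url.
        if not config.get("url") and not config.get("command")
    )


print(servers_without_url(SAMPLE))  # ['gmail', 'google-drive']
```

To check the real file, pass its contents to `servers_without_url` in place of `SAMPLE`.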

## Permissions

Permissions are set on the connector itself: each of its tools can be set to allow, ask or block. The skills never go beyond those settings. See the README for the settings recommended for scheduled runs.
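
The three settings can be sketched as a per-tool check. This is only a model of the behavior, not how Claude implements it: the tool names, `may_run` and the `approve` callback are hypothetical.

```python
from enum import Enum
from typing import Callable, Dict


class Setting(Enum):
    ALLOW = "allow"
    ASK = "ask"
    BLOCK = "block"


def may_run(tool: str, settings: Dict[str, Setting], approve: Callable[[str], bool]) -> bool:
    """Hypothetical check: decide whether one tool call can go ahead."""
    setting = settings[tool]
    if setting is Setting.ALLOW:
        return True
    if setting is Setting.BLOCK:
        return False
    return approve(tool)  # ask: the person decides


# Hypothetical tool names for a CRM connector.
crm = {
    "search_deals": Setting.ALLOW,
    "update_deal": Setting.ASK,
    "delete_deal": Setting.BLOCK,
}

print(may_run("search_deals", crm, lambda tool: False))  # True
print(may_run("delete_deal", crm, lambda tool: True))    # False
```

In this sketch, a tool set to ask runs only when someone approves it, so the choice between allow and ask matters most when nobody is watching the run.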
