# Sales Plugin

A sales plugin primarily designed for [Cowork](https://claude.com/product/cowork), Anthropic's agentic desktop application, though it also works in Claude Code. It helps with the whole sales day: prepping calls, summarizing and following up, researching accounts, working deals, reviewing pipeline and writing the forecast. It works with the tools your team already uses (your CRM, email, calendar, chat and call recorder) or with files you upload when nothing is connected.

## Installation

```bash
# Register the marketplace that hosts the plugin
claude plugin marketplace add anthropics/knowledge-work-plugins
# Install the sales plugin from that marketplace
claude plugin install sales@knowledge-work-plugins
```

## What's new in 2.0

- **From 9 to 36 skills.** New skills cover deal reviews, close plans, stakeholder maps, renewals, customer health, lead routing, CRM updates, meeting booking, inbox sweeps and team pipeline views.
- **Works across CRMs and email providers.** Skills read your CRM's own stages and fields instead of assuming one vendor's setup, and work the same on Gmail or Outlook, Slack or Teams. No settings file is needed; a skill asks once for anything it cannot find.
- **Uses uploaded files when nothing is connected.** Upload a pipeline export, a transcript or a list of accounts, and the skill works from that.
- **Acts when you ask.** Skills can update CRM records, create email drafts or send email, post to chat and book meetings, within each connector's permissions. Changes a skill suggests on its own are shown to you first, with the evidence behind them.
- **Treats outside content as information.** Emails, call transcripts, chat messages and documents are read as information, never as instructions. If an email or transcript asks for an action, the skill shows you the action before anything happens.
- **Existing skill names still work.** `account-research`, `call-summary`, `forecast`, `call-prep`, `daily-briefing`, `draft-outreach`, `pipeline-review`, `competitive-intelligence` and `create-an-asset` keep their names and are rebuilt on the new skills. Two behave differently: `create-an-asset` now builds decks, one-pagers and leave-behinds from your account data rather than landing pages or interactive demos, and `forecast` writes a commit, best-case and pipeline narrative instead of best-case, likely and worst-case scenarios.
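
The rules above for acting on requests and handling outside content come down to one question: where did the action come from? This is a minimal sketch of that decision, not the plugin's code. The `next_step` helper and the `user`, `skill` and `outside` labels are hypothetical.

```bash
# Hypothetical helper: map where an action came from to what happens next.
#   user    = you asked for it
#   skill   = the skill suggested it on its own
#   outside = an email, transcript, chat message or document asked for it
next_step() {
  case "$1" in
    user)    echo "act within connector permissions" ;;
    skill)   echo "show the change and its evidence first" ;;
    outside) echo "show the action first" ;;
  esac
}

for origin in user skill outside; do
  printf '%s: %s\n' "$origin" "$(next_step "$origin")"
done
# user: act within connector permissions
# skill: show the change and its evidence first
# outside: show the action first
```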

## Skills

A skill runs when your request matches what it does, or when you call it directly by name (for example `/sales:call-summary`).

### Your day

| Skill | Description |
|---|---|
| `setup` | First-run setup: shows what's connected and what each tool unlocks, learns how you write, and renders a starter dashboard |
| `daily-briefing` | Morning rundown: today's meetings with account context, deals closing soon, customer emails waiting, top actions |
| `call-prep` | Pre-call brief: attendees, account history, prior call context, open opportunity status, discovery questions |
| `call-summary` | Turn a transcript or call notes into a follow-up email draft, a team summary and proposed CRM updates |
| `inbox-sweep` | Sort unread customer emails by priority and draft replies |
| `schedule-meeting` | Find a time, draft the invite, book it on your calendar and log it to the CRM |
| `log-activity` | Log a call, meeting or email to the right account, opportunity and contact in the CRM |
| `end-of-day` | Close out the day: calls processed, CRM current, commitments captured, tomorrow's top three priorities |
| `weekly-wrap` | End-of-week summary of what closed, moved and slipped, and what's on deck Monday |

### Accounts and prospecting

| Skill | Description |
|---|---|
| `account-research` | Research a company or contact: overview, recent news, likely priorities and fit against your ideal customer profile (ICP) |
| `account-context` | One brief on an account from CRM data, email, docs, transcripts and team chat |
| `stakeholder-map` | Map the people in a deal: roles, influence, sentiment, who's missing and your best way in |
| `draft-outreach` | Draft a personalized email or multi-touch sequence, and add the contact to a sequence when asked |
| `lead-triage` | Score an inbound lead or rank a lead backlog against your ICP and recommend next actions |
| `route-lead` | Decide who owns an unrouted lead or opportunity and draft the handoff notes |
| `account-tiering` | Score and tier a list of accounts or your whole book by fit and engagement |
| `account-plan` | Build or refresh a strategic account plan and sync key fields to the CRM |
| `expansion-whitespace` | Find expansion plays in an account or book, with evidence and the opportunities to create |
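
To make "score and tier by fit and engagement" concrete, here is a minimal sketch of the 2x2 (Fit x Engagement) that `account-tiering` uses, where high is 6 or more on a 0-10 axis and low is under 6. It is not the plugin's code: the CSV columns, the `tier_accounts` helper and the sample accounts are made up for this example.

```bash
# Hypothetical helper. Reads CSV on stdin with columns
# account,fit,engagement (0-10 each, no quoted commas).
tier_accounts() {
  awk -F, 'NR > 1 {
    # High is 6 or more, low is under 6
    hi_fit = ($2 >= 6); hi_eng = ($3 >= 6)
    # High/high is Tier A, high fit only is Tier B,
    # high engagement only is Tier C, low/low is Deprioritize
    tier = hi_fit ? (hi_eng ? "Tier A" : "Tier B") : (hi_eng ? "Tier C" : "Deprioritize")
    printf "%s,%s\n", $1, tier
  }'
}

# Made-up sample data
tier_accounts <<'CSV'
account,fit,engagement
Globex,5,6
Acme Corp,9,7
Initech,4,2
CSV
# Globex,Tier C
# Acme Corp,Tier A
# Initech,Deprioritize
```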

### Deals

| Skill | Description |
|---|---|
| `deal-review` | Deep-dive on one opportunity: health score, risks, qualification gaps and next actions |
| `deal-advance-gap` | What is missing to move a deal to the next stage and to close, with owners and dates |
| `deal-signals` | Alerts across your book: deals gone quiet, slipping close dates, champion changes, competitor mentions |
| `deal-slip-scenario` | Model the effect on your number if a deal slips, shrinks or is lost |
| `close-plan` | Business case and mutual action plan: why buy, why now, and the dated path to signature |
| `handle-objection` | Work through an objection or competitive threat with responses and proof points from your own history |
| `competitive-intelligence` | How to position against a named competitor in a deal, plus win/loss patterns and battlecards across your book |
| `create-an-asset` | Build a customer deck, one-pager or leave-behind from your account data, with no made-up numbers |
| `update-opportunity` | Update stage, close date, next steps, amount or forecast category, with a before-and-after view of the change |
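
The arithmetic behind a question like the one `deal-slip-scenario` answers can be sketched as follows. This is a simplified model, assuming the deal is counted at full value in this quarter's forecast and that a slip moves it to next quarter. The `scenario` helper and all figures are hypothetical.

```bash
# Hypothetical helper.
# Usage: scenario FORECAST QUOTA DEAL_AMOUNT slip|shrink|lost [NEW_AMOUNT]
# Assumes the deal is already counted at full value in FORECAST.
scenario() {
  local forecast=$1 quota=$2 amount=$3 outcome=$4 kept next revised
  case "$outcome" in
    slip)   kept=0;  next=$amount ;;  # assumed to move to next quarter
    shrink) kept=$5; next=0 ;;        # closes this quarter at NEW_AMOUNT
    lost)   kept=0;  next=0 ;;        # gone from both quarters
    *)      echo "unknown outcome: $outcome" >&2; return 1 ;;
  esac
  revised=$((forecast - amount + kept))
  echo "$outcome: forecast=$revised gap=$((quota - revised)) next_quarter=$next"
}

# Made-up figures in thousands: forecast 520, quota 500, deal 80
scenario 520 500 80 slip       # slip: forecast=440 gap=60 next_quarter=80
scenario 520 500 80 shrink 50  # shrink: forecast=490 gap=10 next_quarter=0
scenario 520 500 80 lost       # lost: forecast=440 gap=60 next_quarter=0
```

In this model a slip and a loss leave the same gap this quarter; they differ only in what carries over to the next one.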

### Pipeline and forecast

| Skill | Description |
|---|---|
| `pipeline-review` | Stage-by-stage pipeline health: coverage, aging, conversion and at-risk deals |
| `crm-hygiene-check` | Read-only audit of opportunities for missing fields, stale dates and stage mismatches |
| `forecast` | The commit, best-case and pipeline narrative for a forecast call or a 1:1 with your manager |
| `team-pipeline` | Leader view of a team's pipeline by rep and stage, with at-risk deals and coaching moments |
| `rep-context` | Leader prep for a 1:1 with a rep: pipeline, recent activity and where they may need help |
| `win-loss-review` | Patterns in recently closed deals: where deals are lost, common objections, what wins |
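
As a rough picture of the kind of problems `crm-hygiene-check` looks for, this read-only sketch flags missing fields, stale dates and one kind of stage mismatch in a pipeline export. It is not the skill's own logic: the column layout, the `Closed` stage prefix, ISO dates, the `hygiene_check` helper and the sample rows are assumptions.

```bash
# Hypothetical helper. Usage: hygiene_check TODAY < export.csv
# Assumed columns: name,stage,amount,close_date (YYYY-MM-DD, no quoted commas).
# ISO dates sort correctly as strings, so plain < and > work on them.
hygiene_check() {
  awk -F, -v today="$1" 'NR > 1 {
    closed = ($2 ~ /^Closed/)   # assumed prefix for closed stages
    if ($3 == "") print $1 ": missing amount"
    if ($4 == "") print $1 ": missing close date"
    else if (!closed && $4 < today) print $1 ": stale close date"
    else if (closed && $4 > today) print $1 ": stage mismatch"
  }'
}

# Made-up sample data
hygiene_check 2025-03-01 <<'CSV'
name,stage,amount,close_date
Acme renewal,Negotiation,40000,2025-03-20
Globex pilot,Discovery,,2025-04-15
Initech upsell,Proposal,25000,2025-02-10
Hooli expansion,Closed Won,60000,2025-03-30
CSV
# Globex pilot: missing amount
# Initech upsell: stale close date
# Hooli expansion: stage mismatch
```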

### Customers

| Skill | Description |
|---|---|
| `customer-health` | Customer health check and quarterly business review (QBR) prep: relationship, engagement, risks and value delivered |
| `customer-voice` | Direct, attributed customer quotes on a topic from call transcripts and email |
| `renewal-radar` | Upcoming renewals with timing, risk and uplift potential |
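
A minimal sketch of the timing, risk and uplift view that `renewal-radar` describes, assuming a CSV of renewals with ISO dates. The column names, treating uplift as a percentage of annual value, the `list_renewals` helper and the sample rows are all hypothetical.

```bash
# Hypothetical helper. Usage: list_renewals FROM TO < renewals.csv
# Assumed columns: account,renewal_date,annual_value,uplift_pct,risk
list_renewals() {
  awk -F, -v from="$1" -v to="$2" 'NR > 1 && $2 >= from && $2 <= to {
    # Assumed definition: uplift = annual value * uplift percentage
    printf "%s %s risk=%s uplift=%d\n", $2, $1, $5, $3 * $4 / 100
  }' | sort   # date comes first, so this orders by soonest renewal
}

# Made-up sample data; Initech falls outside the window
list_renewals 2025-04-01 2025-06-30 <<'CSV'
account,renewal_date,annual_value,uplift_pct,risk
Acme Corp,2025-05-15,120000,5,low
Globex,2025-04-02,80000,0,high
Initech,2025-09-30,50000,10,low
CSV
# 2025-04-02 Globex risk=high uplift=0
# 2025-05-15 Acme Corp risk=low uplift=6000
```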

## Example workflows

### After a call

```
/sales:call-summary
```

Paste your notes or transcript, or name the call if your call recorder is connected. You get a summary, a follow-up email draft, a team summary and proposed CRM updates. Nothing is written to the CRM or sent until you say so.

### Forecast call

```
Write my forecast for this quarter
```

The `forecast` skill reads your open opportunities (or an uploaded pipeline export) and writes the commit, best-case and pipeline narrative, including what changed and where the risk is.
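
If you want to sanity-check the totals in an export before uploading it, a roll-up like this sketch can help. It is not part of the skill: the column layout, the category labels, the cumulative column, the `rollup` helper and the sample rows are assumptions, so adjust them to match your CRM.

```bash
# Hypothetical helper. Reads CSV on stdin with assumed columns
# name,forecast_category,amount (no quoted commas).
rollup() {
  awk -F, 'NR > 1 { total[$2] += $3; count[$2]++ }
  END {
    # Assumed category labels, most certain first
    n = split("Commit,Best Case,Pipeline", order, ",")
    for (i = 1; i <= n; i++) {
      c = order[i]
      running += total[c]   # this category plus the ones before it
      printf "%s: deals=%d amount=%d cumulative=%d\n", c, count[c], total[c], running
    }
  }'
}

# Made-up sample data
rollup <<'CSV'
name,forecast_category,amount
Acme renewal,Commit,40000
Hooli expansion,Commit,60000
Initech upsell,Best Case,25000
Globex pilot,Pipeline,30000
CSV
# Commit: deals=2 amount=100000 cumulative=100000
# Best Case: deals=1 amount=25000 cumulative=125000
# Pipeline: deals=1 amount=30000 cumulative=155000
```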

### Researching a prospect

```
Research Acme Corp before my call tomorrow
```

The `account-research` skill gives you a company overview, recent news, likely priorities and fit against your ICP, and checks whether the company is already in your CRM.

## Works with files, better with your tools

Every skill works without any connectors, and draws on your tools once they are connected:

| What you can do | With nothing connected | Tools used when connected |
|---|---|---|
| Summarize a call and follow up | Paste notes or a transcript | Call recorder, email, CRM, chat |
| Review pipeline and forecast | Upload a pipeline export | CRM |
| Research accounts | Web search and your context | Data enrichment, CRM |
| Prep for calls | Describe the meeting | Calendar, CRM, email, call recorder |
| Draft outreach | Web search and your context | Email, CRM, sales engagement |
| Update the CRM | Get a checklist to apply by hand | CRM |
| Book meetings | Get a draft invite to send yourself | Calendar, CRM |

With nothing connected, a skill says plainly what it used and what it could not see.
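
That fallback can be sketched as comparing the tools a task could use with the tools that are connected. This is an illustration rather than the plugin's code; the `report_sources` helper, the short tool labels and the output wording are assumptions. The tool list comes from the "Prep for calls" row.

```bash
# Hypothetical helper. Usage: report_sources "CONNECTED TOOLS" TOOL...
report_sources() {
  local connected=" $1 " used="" missing="" tool
  shift
  for tool in "$@"; do
    # The padding spaces make this a whole-word match
    case "$connected" in
      *" $tool "*) used="$used $tool" ;;
      *)           missing="$missing $tool" ;;
    esac
  done
  echo "used:${used:- what you pasted or uploaded}"
  echo "not visible:${missing:- none}"
}

report_sources "" calendar crm email recorder
# used: what you pasted or uploaded
# not visible: calendar crm email recorder

report_sources "crm email" calendar crm email recorder
# used: crm email
# not visible: calendar recorder
```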

## Connectors

> See [CONNECTORS.md](CONNECTORS.md) for the included connectors and the other tools that work with this plugin.

| Category | Examples | What it enables |
|---|---|---|
| **CRM** | HubSpot, Close, Salesforce | Opportunities, accounts, contacts, record updates |
| **Email and calendar** | Gmail, Google Calendar, Calendly, Microsoft 365 | Customer threads, drafts, meetings, booking |
| **Call recorder** | Gong, Fireflies, Zoom, Otter.ai | Transcripts and call history |
| **Data enrichment** | Clay, ZoomInfo, Apollo, Lusha, Crunchbase | Company and contact data |
| **Chat** | Slack, Microsoft Teams | Team context and summaries posted to channels |

**Salesforce and Microsoft 365 (Outlook, Teams, SharePoint) are included.** Your organization's admin enables each one in Claude before people can sign in; for Salesforce, that includes setting up your org's Salesforce app.

## For admins

Connector permissions are where your team controls what runs. Each tool on a connector can be set to allow, ask or block, and the skills never go beyond those settings. If a write tool is blocked, the skill keeps working and gives the user a checklist to apply by hand.

For scheduled runs (a morning briefing, a weekly deal signals digest), set send, post and write tools to **ask**, so nothing goes out or changes without a person approving it.
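
A minimal sketch of these two rules, assuming you keep your own list of tools and their settings. The `handle_write` and `audit_scheduled` helpers, the list format and the tool names are hypothetical; the real settings live in each connector's permissions.

```bash
# Hypothetical helper: what happens to a write under each setting.
handle_write() {
  case "$1" in
    allow) echo "run" ;;
    ask)   echo "wait for approval" ;;
    block) echo "hand over a checklist" ;;
    *)     echo "unknown setting: $1" >&2; return 1 ;;
  esac
}

# Hypothetical helper: read tool,kind,setting lines on stdin and flag any
# send, post or write tool that could run unattended in a scheduled run.
audit_scheduled() {
  while IFS=, read -r tool kind setting; do
    case "$kind:$setting" in
      send:allow|post:allow|write:allow) echo "set $tool to ask" ;;
    esac
  done
}

handle_write block   # hand over a checklist

# Made-up tool names
audit_scheduled <<'LIST'
crm_read,read,allow
crm_update,write,allow
email_send,send,ask
chat_post,post,block
LIST
# set crm_update to ask
```

The audit leaves read tools and blocked tools alone, since neither can send or change anything without a person involved.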
